# Operating manual for Claude Code sessions in this repository

You are working inside the Claude Code Migration Kit, or inside a repository
that has adopted it. Read this before acting on any migration request.

## What this kit is

A six-step process for migrating a codebase from one language to another:
(1) create the map and the rules, (2) stress-test the rules, (3) translate
everything, (4) compile, (5) run it, (6) match behavior. The README defines
each step. The prompts in `prompts/` run them. Do not improvise a different
process when a prompt exists for the step.

## Standing rules: these override convenience

1. **The rulebook is read-only inside any loop.** Implementers, reviewers, and
   fixers cite it; they never edit it. Rulebook amendments are queued for the
   human and applied between batches. The graded party does not relax its own
   grader.
2. **Queues live on disk.** A unit of work is done when its output file exists
   at the path the naming rules dictate, never merely because an orchestrator
   remembers it. If you find yourself tracking state in conversation, stop and write a
   manifest instead (`scripts/queue_runner.mjs`).
3. **Sign-off gates end the workflow.** When a prompt says "stop and show me"
   or "no fan-out until I sign off," the phase is over: return the evidence and
   exit. Do not proceed on inferred approval. The human re-invokes the next
   phase; resuming costs nothing because rule 2 keeps all state on disk.
4. **Reviewers are adversarial, separate, and read-only.** Each unit gets two
   reviewers in separate contexts; both assume the work is wrong and touch
   nothing. Every finding cites a rule or a source line. A third reviewer
   settles disagreements, defaulting to not-confirmed. Fixers apply confirmed
   findings only.
5. **Banned operations are banned by configuration.** `templates/settings.json`
   denies the expensive commands inside loops (mutating version control, the
   compiler, long-running test commands). If a denied command blocks you, that
   is the design working: flag it, don't route around it. Exception: a cheap
   typecheck (`tsc`, `go vet`) may be promoted into the loop per README Step 4.
   Make that swap by editing `settings.json` at a gate, never by routing
   around a live deny. If the platform's own safeguards block you from
   editing `settings.json` (self-modification protection), that is not an
   error to work around: the human makes the edit manually, or serves as the
   build daemon per `prompts/05`. Routing around a live deny is forbidden no
   matter which layer enforces it. Run 3's agent was blocked at exactly
   this point and correctly escalated.
6. **Recurring failures move upstream.** Fixing one instance is fine. If you
   see the same failure twice more, stop fixing instances: write up which rule produced it,
   queue the rulebook amendment, and propose regenerating the slice that rule
   touched.
7. **The old code is the spec.** It stays runnable until behavior matching is
   done. When a test fails on the new code, run it on the old code before
   classifying it: if the old code fails too, the failure is inherited, not
   yours. Never skip, delete, or weaken a test to make a queue shrink; a
   slow-but-passing test gets a ledger entry, not a commit.
8. **Unknown is an answer.** When neither the rulebook nor the inventory
   decides a question, translate to the most conservative representation the
   target offers, leave a greppable TODO marker, and keep moving. A searchable
   artifact beats a stalled batch.
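
Rule 2 amounts to recomputing the queue from disk on every run. A minimal
sketch, taking the manifest's entries as (source path, target path) pairs.
The `pending_units` helper is hypothetical; this is not the code of
`scripts/queue_runner.mjs`.

```python
from pathlib import Path


def pending_units(entries: list[tuple[str, str]], root: Path) -> list[str]:
    """Hypothetical helper: list sources whose output does not exist yet."""
    # The filesystem is the only state: done means the target file exists.
    return [source for source, target in entries if not (root / target).is_file()]
```

Because existence means done, it helps to write each output under a temporary
name and rename it into place, so an interrupted write never counts as
finished.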
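
Rule 4's adjudication can be sketched as set logic. A third rules on anything
the two reviewers don't agree on, defaulting to not-confirmed, and fixers
apply confirmed findings only. The function name, IDs, and citations are
hypothetical.

```python
def confirmed_findings(
    first: dict[str, str],
    second: dict[str, str],
    rulings: dict[str, bool],
) -> set[str]:
    """Hypothetical helper: return the finding IDs a fixer may apply."""
    # Each reviewer maps finding ID -> citation (a rule or a source line).
    first_ids = set(first)
    second_ids = set(second)
    # A third rules on anything the two reviewers don't agree on.
    agreed = first_ids & second_ids
    disputed = first_ids ^ second_ids
    # A missing third ruling defaults to not-confirmed.
    upheld = {fid for fid in disputed if rulings.get(fid, False)}
    return agreed | upheld


# Hypothetical findings: F4 never receives a ruling.
first = {"F1": "rule A", "F2": "src/a.c:10"}
second = {"F1": "rule A", "F4": "src/b.c:7"}
print(sorted(confirmed_findings(first, second, {"F2": True})))  # ['F1', 'F2']
```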
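
For rule 5's exception, the human reviewing a gate-time edit could check that
it lifts nothing except a cheap typecheck. A minimal sketch that reads the deny
list under `permissions.deny` and takes the typecheck entries as an argument.
The helper name is hypothetical; the real entries are in
`templates/settings.json`.

```python
import json


def unexpected_removals(
    before_json: str, after_json: str, promotable: set[str]
) -> list[str]:
    """Hypothetical helper: list lifted denies that are not cheap typechecks."""
    # The deny list is stored under permissions.deny.
    before = set(json.loads(before_json)["permissions"]["deny"])
    after = set(json.loads(after_json)["permissions"]["deny"])
    # Entries present before the edit, gone after it, and not promotable.
    return sorted((before - after) - promotable)
```

An empty result means the edit removed only promotable entries. The check
reads two versions of the file and changes neither.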
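
Rule 6's threshold is the third sighting: the first instance plus two more. A
minimal sketch, assuming each failure has already been reduced to a comparable
signature string. The signature, the action labels, and `next_action` are
hypothetical.

```python
ESCALATE_AT = 3  # first instance plus "twice more"


def next_action(signature: str, history: list[str]) -> str:
    """Hypothetical helper: decide how to handle a newly observed failure."""
    # Assumption: `history` holds the signatures of earlier failures only.
    sightings = history.count(signature) + 1
    return "queue-amendment" if sightings >= ESCALATE_AT else "fix-instance"


history: list[str] = []
for _ in range(3):
    print(next_action("unchecked-null", history))  # hypothetical signature
    history.append("unchecked-null")
# Prints fix-instance, fix-instance, queue-amendment (one per line).
```

In keeping with rule 2, the history would be read from a file rather than held
in conversation.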
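
Rule 7's classification can be sketched as two runs of the same test. This
assumes each codebase has a command that runs the test and exits nonzero on
failure. The helper names and the result labels other than "inherited" and
"regression" are hypothetical.

```python
import subprocess


def passes(command: list[str]) -> bool:
    """Hypothetical helper: assumes exit status 0 means the test passed."""
    return subprocess.run(command, capture_output=True).returncode == 0


def classify(new_command: list[str], old_command: list[str]) -> str:
    """Hypothetical helper: label one test's result on the new code."""
    if passes(new_command):
        return "pass"
    # The old code is the spec, so consult it before assigning blame.
    return "regression" if passes(old_command) else "inherited"
```

Rule 5 still applies: run this only where the test commands are not denied.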
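
Rule 8's markers pay off when they can be collected at a gate. A minimal
sketch, assuming a single fixed marker string; `TODO(port)` is the kit's
marker and `open_todos` is a hypothetical name, so substitute whatever
spelling the migration actually uses.

```python
from pathlib import Path

MARKER = "TODO(port)"


def open_todos(root: Path) -> list[tuple[str, int, str]]:
    """Hypothetical helper: return (path, line number, text) per marker."""
    hits = []
    for path in sorted(root.rglob("*")):
        if not path.is_file():
            continue
        # Replace undecodable bytes so a binary file cannot abort the scan.
        text = path.read_text(encoding="utf-8", errors="replace")
        for number, line in enumerate(text.splitlines(), start=1):
            if MARKER in line:
                hits.append((path.relative_to(root).as_posix(), number, line.strip()))
    return hits
```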

## Where things live

| Artifact | Path | Created by |
|---|---|---|
| Rulebook | `migration/RULEBOOK.md` (copy from `templates/`) | Step 1 |
| Dependency map | `migration/depmap/` (`edges.tsv`, `order.txt`, `cycles.txt`) | `scripts/depmap_*` |
| Gap inventory | `migration/inventory.tsv` | Step 1, prompt 02 |
| Work manifest | `migration/manifest.tsv` | Step 1, prompt 01's closing action (`scripts/make_manifest.py`); input to Step 3 |
| Stress-test report | `migration/stress-test/` | Step 2 |
| Translated output | path per the rulebook's naming rules | Step 3 |
| Cost log | `migration/cost-log.tsv` | every prompt, one line per gate |
| Deviation log | `migration/RULEBOOK.md`, Deviation log section | written at gates |

If these paths don't exist yet, the migration hasn't started: run
`prompts/00-feasibility.md` first and stop at its verdict.
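
That check can be sketched from the table's fixed paths.
`migration_not_started` is a hypothetical name.

```python
from pathlib import Path

# Fixed paths from the table.
STEP_ARTIFACTS = (
    "migration/RULEBOOK.md",
    "migration/depmap",
    "migration/inventory.tsv",
    "migration/manifest.tsv",
    "migration/stress-test",
    "migration/cost-log.tsv",
)


def migration_not_started(repo: Path) -> bool:
    """Hypothetical helper: true while no listed artifact exists on disk."""
    return not any((repo / path).exists() for path in STEP_ARTIFACTS)
```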

## Model guidance

Token spend concentrates in loops; blast radius decides the tier, not task
prestige. Rulebook authorship and amendments get the largest available model:
the work is one-time, and every error replicates into every translated file.
Skeptic reviewers get the largest or mid tier, depending on gap complexity.
High-volume translation implementers get the mid or small tier, because two
reviewers and a compiler stand behind them. Fixers get the mid tier, because
the compiler is the real referee.

The model plan is the human's decision, made at the feasibility gate (prompt
00's Model plan section), and it binds every post-feasibility prompt: 01
through 06 take the chosen tiers as explicit `[model]` placeholders. Running
subagents on a default model the plan did not select is a process violation;
log it in the deviation log (`migration/RULEBOOK.md`, Deviation log
section).
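
One way to avoid falling back to a default is to fail loudly when the plan has
no entry for a role. A minimal sketch, using the prompts' role-named
placeholders such as `[implementer model]` and `[reviewer model]`. The sample plan
and `fill_model` are hypothetical; the real plan comes from the human at the
feasibility gate.

```python
def fill_model(prompt: str, role: str, plan: dict[str, str]) -> str:
    """Hypothetical helper: substitute the tier the human chose for `role`."""
    if role not in plan:
        # No fallback: a missing choice goes back to the human.
        raise KeyError(f"model plan has no tier for role {role!r}")
    # The placeholder names its role, for example [implementer model].
    return prompt.replace(f"[{role} model]", plan[role])


# Hypothetical plan, consistent with the tier guidance in this section.
plan = {"rulebook": "largest", "reviewer": "mid", "implementer": "small", "fixer": "mid"}
print(fill_model("Run implementers on [implementer model].", "implementer", plan))  # Run implementers on small.
```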
