# Claude Code Migration Kit

A starter kit for running large-scale language migrations with Claude Code: the
prompts, templates, and scripts behind the process described in
**How Anthropic runs large-scale code migrations with Claude Code**.

This kit defaults to **structure-preserving migrations** — same architecture,
same data structures, new language. That's the case where the process below is
mechanical enough to template. If you're redesigning as you migrate, read
[If you're redesigning](#if-youre-redesigning) first: parts of this kit change,
and one part becomes invalid.

> **Provenance:** these prompts are reconstructions, not transcripts. They were
> generalized and reviewed against real production migrations, including Bun's
> 1M+ line Zig→Rust port. The real artifacts were messier and more specific: the Bun
> port's "prompt" was a 576-line rulebook
> ([PORTING.md](https://github.com/oven-sh/bun/commit/46d3bc29f270fa881dd5730ef1549e88407701a5))
> and a one-sentence kickoff.

> **Status:** Reference code. This repo is a companion to the blog post and is
> not actively maintained. Issues and PRs are not monitored.

## Quick start

1. Clone the kit inside (or adjacent to) the repo you're migrating:
   `git clone <kit> ./migration-kit`.
2. Copy or `@`-import the kit's `CLAUDE.md` into the target repo's `CLAUDE.md`
   before the six steps below begin — it's the operating manual every session
   reads.
3. Optional: install the skill with
   `cp -r migration-kit/skill ~/.claude/skills/code-migration`, then replace
   `[kit path]` inside the installed `SKILL.md`.
4. Open Claude Code in the target repo and paste `prompts/00-feasibility.md`
   with its placeholders filled.
5. Make sure you have a judge before Step 1. If your existing test suite hits
   the public surface (or already lives in a third language), it's your judge —
   carry it into Step 6. If it imports internals that die with the old language,
   run `prompts/00b-judge-setup.md` to build a portable parity harness and
   validate it (against the original *and* against deliberately broken code)
   before any translation. No judge, no exit condition.
6. Before any translation fan-out (prompt 03 onward), copy
   `templates/settings.json` to the target repo's `.claude/settings.json`
   yourself (see `templates/settings.README.md`). Step 2's pilot needs the
   denies live; they stay active through Step 4 (prompt 05), and the test
   denies are re-activated for Step 6's fix loops. Prompts 03 and 04 verify
   the file exists and stop without it, because in one early test run this
   step was silently skipped and nothing caught it.
7. Then work `prompts/01`–`06` in order, one gate at a time.
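
Validating a judge (item 5) is a two-sided check: it must accept the original
and reject code you broke on purpose. A minimal sketch, assuming the judge is a
list of input/output scenarios; the slug function, scenarios, and mutants are
all hypothetical stand-ins, not part of the kit:

```python
from typing import Callable

Impl = Callable[[str], str]

# Hypothetical scenarios: (input, output recorded from the original code).
SCENARIOS = [("a b", "a-b"), ("  a  b ", "a-b"), ("A B", "a-b")]


def judge(impl: Impl) -> bool:
    """Pass only if every scenario reproduces the recorded output."""
    return all(impl(given) == expected for given, expected in SCENARIOS)


def original(text: str) -> str:
    """Hypothetical stand-in for the code being migrated."""
    return "-".join(text.lower().split())


# Hypothetical, deliberately broken variants the judge must reject.
MUTANTS = {
    "keeps case": lambda t: "-".join(t.split()),
    "splits on single spaces": lambda t: "-".join(t.lower().split(" ")),
}


def validate_judge(reference: Impl, mutants: dict[str, Impl]) -> list[str]:
    """Return the reasons not to trust the judge; empty means both checks held."""
    problems = [] if judge(reference) else ["rejects the original"]
    problems += [f"missed: {name}" for name, m in mutants.items() if judge(m)]
    return problems


print(validate_judge(original, MUTANTS))  # []
```

A missed mutant points at a scenario you still need to write.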

## Should you migrate at all?

Start with `prompts/00-feasibility.md`. Paste it into Claude Code in your repo.
It produces a read-only report: the case for leaving, three committed calls
(structure-preserving or redesign, what verification costs, whether your tests
survive), a sketch of the six steps for your repo, and a verdict. "Don't
migrate" is a valid outcome. Nothing else in this kit matters until that
report says go.

## The six steps

Every step below follows the same doctrine: **you don't fix the code — you fix
the process that produced the code.** Individual failures get burned down by
fixer agents; recurring failures indict a rule, and the rule gets amended.

| Step | What happens | Kit artifact |
|---|---|---|
| 1. Create the map and the rules | Dependency map orders the work; gap inventory traces what the target language demands; the rulebook decides every translation question once | `scripts/depmap_*`, `prompts/01`, `prompts/02`, `templates/RULEBOOK.md`, `templates/inventory.tsv` |
| 2. Stress-test the rules | Dual-translation bakeoff + pilot run on a handful of nasty files; the only surviving output is rule changes | `prompts/03-stress-test.md` |
| 3. Translate everything | Implementer + two adversarial reviewers + fixer per unit, fanned out over a mechanical queue; the compiler waits | `prompts/04-translation-kickoff.md`, `scripts/queue_runner.mjs` |
| 4. Compile | One survey build grades everything; error list becomes a machine queue sliced by module; fixers work without compiler access | `prompts/05-survey-build.md`, `templates/settings.json` (the bans) |
| 5. Run it | Hello world, then smoke tests — the cheap end-to-end proof before the expensive one | — |
| 6. Match behavior | Inherited test suite burndown, or build a parity referee against the old code | your existing test suite is the artifact; `prompts/06-post-parity.md` after the gate |

### Step 1 — Create the map and the rules

Three artifacts, built in parallel, audited together:

1. **The rulebook** (`templates/RULEBOOK.md` — copy it to
   `migration/RULEBOOK.md` in the target repo): every decision a translator could
   make two ways, decided once. The meta-rule: *if two agents could answer
   differently, it goes in the rulebook.* Draft it in a conversation with
   Claude, then have agents survey the codebase for the facts ("how many struct
   fields," "how many uses tree-wide") and adversarial reviewers audit it — one
   mistake class each.
2. **The dependency map** (`scripts/depmap_*.py|.mjs` + `prompts/01`): a
   deterministic script, not agent judgment. Orders the work, finds the cycles
   — at file granularity AND at the target's package granularity. (Bun's port
   had a clean file graph and still hit ~16K compile errors from package-level
   cycles nobody had checked.)
3. **The gap inventory** (`prompts/02` + `templates/inventory.tsv`): one flat
   table of every site where the target language demands something the source
   let you keep in your head — ownership, lifetimes, nullability, interface
   contracts. Implementers grep it; nobody reads it top to bottom.
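
The dependency map checks two granularities because an acyclic file graph can
still collapse into a cyclic package graph. A minimal sketch, assuming one
directory maps to one target package; the file names and helpers are
hypothetical and are not the kit's `depmap_*` scripts:

```python
from graphlib import CycleError, TopologicalSorter
from posixpath import dirname

# Hypothetical input: file -> files it depends on.
FILE_DEPS = {
    "core/log": set(),
    "net/socket": {"core/log"},
    "core/app": {"net/socket"},
}


def order_or_cycle(graph):
    """Return (dependencies-first order, None), or (None, one cycle found)."""
    try:
        return list(TopologicalSorter(graph).static_order()), None
    except CycleError as err:
        return None, err.args[1]


def collapse_to_packages(file_deps):
    """Assumption: a file's directory is its package. Drop same-package edges."""
    packages = {}
    for path, deps in file_deps.items():
        pkg = dirname(path)
        packages.setdefault(pkg, set()).update(
            dirname(dep) for dep in deps if dirname(dep) != pkg
        )
    return packages


file_order, file_cycle = order_or_cycle(FILE_DEPS)
pkg_order, pkg_cycle = order_or_cycle(collapse_to_packages(FILE_DEPS))
print(file_order)         # ['core/log', 'net/socket', 'core/app']
print(sorted(set(pkg_cycle)))  # ['core', 'net']
```

`graphlib` reports one cycle at a time; listing all of them at once would take
a strongly-connected-components pass instead.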

The sign-off gates in these prompts work like this: a workflow runs its phase
to completion, returns the evidence, and exits. **Your sign-off is the act of
kicking off the next one.** Every queue is defined by what exists on disk, so
stopping is free and resuming is a re-invocation, not a recovery. When a
prompt says "use a workflow," it means: run the phase as parallel subagents
that complete and stop at the gate — in stock Claude Code, that's a Task/Agent
fan-out.
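
The shape of a gated phase, sketched with threads standing in for subagents.
`run_phase`, the worker, and the evidence file name are hypothetical; the point
is that the phase writes its evidence and returns without starting the next one:

```python
import json
import tempfile
from concurrent.futures import ThreadPoolExecutor
from pathlib import Path


def run_phase(units, worker, evidence_path: Path) -> dict:
    """Fan out over the units, wait for all of them, record evidence, stop."""
    with ThreadPoolExecutor(max_workers=4) as pool:
        results = dict(zip(units, pool.map(worker, units)))
    evidence_path.write_text(json.dumps(results, indent=2))
    return results  # No call to the next phase: a human starts that one.


with tempfile.TemporaryDirectory() as tmp:
    path = Path(tmp) / "phase-evidence.json"  # hypothetical file name
    run_phase(["log", "socket"], lambda unit: f"{unit}: audited", path)
    evidence = json.loads(path.read_text())

print(evidence)  # {'log': 'log: audited', 'socket': 'socket: audited'}
```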

### Step 2 — Stress-test the rules

The rulebook has never met real code. Before any fan-out, run two checks. In
the **bakeoff**, two translators work in separate contexts: one follows the
rules, the other never learns they exist, and a diff inspector turns every
difference into a verdict on a rule. In the **pilot**, the production pipeline
runs exactly as the fan-out will run it, graded on obedience, not output
quality. Amendments are queued for you, never self-applied. See
`prompts/03-stress-test.md`.
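
One way to hand the inspector its work is to split the two translations into
differing hunks, each awaiting a verdict. A minimal sketch using a line diff;
the record fields and the Rust snippets are hypothetical:

```python
import difflib


def divergences(ruled: str, native: str) -> list[dict]:
    """Return one record per hunk where the two translations differ."""
    a, b = ruled.splitlines(), native.splitlines()
    matcher = difflib.SequenceMatcher(a=a, b=b, autojunk=False)
    return [
        # Hypothetical record shape; the inspector fills in "verdict".
        {"ruled": a[i1:i2], "native": b[j1:j2], "verdict": None}
        for tag, i1, i2, j1, j2 in matcher.get_opcodes()
        if tag != "equal"
    ]


# Hypothetical outputs from the two translators.
RULED = "fn size(items: &[u8]) -> usize {\n    items.len()\n}"
NATIVE = "fn size(items: &Vec<u8>) -> usize {\n    items.len()\n}"

hunks = divergences(RULED, NATIVE)
print(len(hunks))  # 1
```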

### Step 3 — Translate everything

The kickoff prompt is deliberately short (`prompts/04`) because by now the
rulebook is the prompt. The queue is mechanical: every manifest entry with no
output file on disk yet (`scripts/queue_runner.mjs`). The manifest,
`migration/manifest.tsv`, is a Step 1 output: prompt 01's closing action
generates it from the dependency map's order with `scripts/make_manifest.py`.

Don't run the compiler; it grades everything in the next step. Ban the
expensive operations by configuration, not by request: you copy
`templates/settings.json` to the target repo's `.claude/settings.json` before
prompt 03 (Step 2's pilot needs the denies live). The denies stay active
through Step 4 (prompt 05), and the test denies are re-activated for Step 6's
fix loops (see `templates/settings.README.md`).
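
The queue rule fits in a few lines. A minimal sketch, not `queue_runner.mjs`
itself, with the manifest entries given as sample pairs of source file and
output file (the file names are hypothetical):

```python
import tempfile
from pathlib import Path


def pending(entries: list[tuple[str, str]], root: Path) -> list[str]:
    """Return manifest entries, in order, whose output file does not exist yet."""
    return [source for source, output in entries if not (root / output).exists()]


with tempfile.TemporaryDirectory() as tmp:
    root = Path(tmp)
    entries = [("log.zig", "log.rs"), ("app.zig", "app.rs")]
    before = pending(entries, root)
    (root / "log.rs").write_text("// translated\n")  # simulate one finished unit
    after = pending(entries, root)

print(before)  # ['log.zig', 'app.zig']
print(after)   # ['app.zig']
```

Existence only means "done" if a half-written file never appears at the target
path, so writing to a temporary name and renaming is the safer habit.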

### Step 4 — Compile

One scripted **survey build** runs the compiler across everything and emits the
error list as a machine queue, sliced by module, leaves-to-root. Parallel
fixers work the queue **without compiler access** — the daemon that owns the
build is the only process that runs it. Repeat until clean.
`prompts/05-survey-build.md` runs this step. With denies active, the standard
transport is `scripts/build_daemon.sh`: the human starts it once, it reruns
the build when the tree changes, and fixers consume the numbered
`migration/build-output-rN.txt` files. In one early test a human relayed every
build by hand — fine for a couple of rounds, not for fifty.
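
Turning one build log into that queue is a group-and-sort. A minimal sketch,
assuming errors look like `module/file:line: error: message` and the module
order comes from the dependency map; the format and sample log are
hypothetical, so adapt the pattern to your compiler:

```python
import re
from collections import defaultdict

# Assumed error format; real compilers differ.
ERROR = re.compile(r"^(?P<module>[^/]+)/\S+?:\d+: error: .+$")


def slice_errors(build_output: str, leaves_to_root: list[str]):
    """Group error lines by module, dependencies first, unknown modules last."""
    by_module = defaultdict(list)
    for line in build_output.splitlines():
        match = ERROR.match(line)
        if match:
            by_module[match["module"]].append(line)
    rank = {module: i for i, module in enumerate(leaves_to_root)}
    return sorted(by_module.items(), key=lambda kv: rank.get(kv[0], len(rank)))


# Hypothetical build log.
LOG = """app/main.rs:3: error: unresolved import
core/log.rs:10: error: mismatched types
warning: unused variable
core/log.rs:22: error: missing lifetime"""

queue = slice_errors(LOG, ["core", "app"])
print([(module, len(errors)) for module, errors in queue])
# [('core', 2), ('app', 1)]
```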

**If your target's typecheck is cheap (TypeScript, Go), this step dissolves
into Step 3** — run the typechecker inside every unit's loop instead of
batching it. The rule: every referee has a price, and the price decides its
position in the loop. Dissolving is an edit to the installed
`.claude/settings.json` at the gate: remove the typecheck denies so the loop
may run the typechecker. If `settings.json` was never installed, there is
nothing to edit and the dissolve silently proceeds with no guardrails at all.
One early run did exactly that, end to end. Install first, then dissolve.
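
If you script that edit, make a missing file fatal. A minimal sketch, assuming
the bans live in a `permissions.deny` list; the two rule strings and the helper
name are hypothetical, so check them against `templates/settings.json`:

```python
import json
import tempfile
from pathlib import Path


def dissolve_typecheck(settings_path: Path, typecheck_denies: set[str]) -> list[str]:
    """Remove only the typecheck denies; refuse to run if nothing is installed."""
    if not settings_path.is_file():
        raise FileNotFoundError(f"install {settings_path} before dissolving")
    settings = json.loads(settings_path.read_text())
    # Assumption: bans are stored under permissions.deny.
    kept = [r for r in settings["permissions"]["deny"] if r not in typecheck_denies]
    settings["permissions"]["deny"] = kept
    settings_path.write_text(json.dumps(settings, indent=2) + "\n")
    return kept


with tempfile.TemporaryDirectory() as tmp:
    path = Path(tmp) / "settings.json"
    rules = ["Bash(tsc:*)", "Bash(npm test:*)"]  # hypothetical deny rules
    path.write_text(json.dumps({"permissions": {"deny": rules}}))
    remaining = dissolve_typecheck(path, {"Bash(tsc:*)"})

print(remaining)  # ['Bash(npm test:*)']
```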

### Step 5 — Run it

Hello world. Then the smallest end-to-end command your binary supports. Cheap
proofs before expensive ones.
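
That ordering can be sketched as a ladder that stops at the first broken rung.
The check list is hypothetical, and the Python interpreter stands in for your
migrated binary so the example runs anywhere:

```python
import subprocess
import sys
from typing import Optional


def first_failure(checks) -> Optional[str]:
    """Run checks in the given order; return the first failing name, else None."""
    for name, command, expected in checks:
        result = subprocess.run(command, capture_output=True, text=True, timeout=30)
        if result.returncode != 0 or result.stdout.strip() != expected:
            return name
    return None


# Hypothetical checks, cheapest first: (name, command, expected stdout).
CHECKS = [
    ("hello world", [sys.executable, "-c", "print('hello')"], "hello"),
    ("smallest command", [sys.executable, "-c", "print(1 + 1)"], "2"),
]

print(first_failure(CHECKS))  # None
```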

### Step 6 — Match behavior

This is where the judge you set up before Step 1 does its job. If your old tests
hit the public surface (CLI, API, exported interface) they were your judge from
the start — run them against the new code, triage every failure by also running
it against the *old* code (regression / inherited / environment), and burn the
queue down. If your tests import source-language internals, the portable parity
harness you built with `prompts/00b-judge-setup.md` is the judge — run it against
both old and new and diff the results. Either way the old code is the executable
spec, the judge was validated against deliberately broken code before you trusted
it, and you've kept it running the whole migration. **Keep it running until the
end.**
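
Two of the triage buckets can be sketched as a decision on one extra run. The
test names are hypothetical.

```python
def triage(old_passes: bool) -> str:
    """Classify a test that already failed against the new code."""
    if old_passes:
        return "regression"   # only the port fails it
    return "inherited"        # the old code fails it too


# Hypothetical failures: name -> old code passes.
FAILURES = {
    "parses_flags": True,
    "rounds_halves": False,
}

verdicts = {name: triage(old_passes) for name, old_passes in FAILURES.items()}
print(verdicts["parses_flags"])  # regression
```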

The done-gate is explicit: every test in the parity referee passes, AND the
original suite has been re-run on the original code with zero inherited
failures, with both counts documented in the report. For redesign migrations
with no inherited suite, the gate is the built parity referee's scenario list,
signed off by the human. After the gate, `prompts/06-post-parity.md` burns down
the deferred `BUG(port)` / `TODO(port)` / `PERF(port)` markers, each fix its
own flagged change, proved by a parity re-run.
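
Both the gate and the marker queue are mechanical. A minimal sketch; the
function names and sample sources are hypothetical, and only the marker
spellings come from the kit:

```python
import re

MARKER = re.compile(r"\b(BUG|TODO|PERF)\(port\)")


def gate_passed(parity_failures: int, inherited_failures: int) -> bool:
    """Both documented counts must be zero."""
    return parity_failures == 0 and inherited_failures == 0


def marker_queue(sources: dict[str, str]) -> list[tuple[str, int, str]]:
    """Return (file, line number, kind) for every deferred marker."""
    return [
        (path, number, match.group(1))
        for path, text in sorted(sources.items())
        for number, line in enumerate(text.splitlines(), start=1)
        for match in MARKER.finditer(line)
    ]


# Hypothetical translated sources.
SOURCES = {
    "log.rs": "fn flush() {}\n// PERF(port): extra copy",
    "app.rs": "// BUG(port): off by one, kept for parity\n// TODO: unrelated",
}

if gate_passed(parity_failures=0, inherited_failures=0):
    print(marker_queue(SOURCES))  # [('app.rs', 1, 'BUG'), ('log.rs', 2, 'PERF')]
```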

One lesson from early testing: debug the referee before believing its verdicts.
In one run, every reported divergence was a false positive: all traced to two
comparator bugs (whitespace handling; `JSON.stringify` converting
`NaN`/`-Infinity` to `null`), none to the port. A referee that fails everything
is usually broken, not right.
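
One cheap defense is to give the comparator its own tests covering those two
bug classes. A minimal sketch, assuming line endings and trailing whitespace
are not significant in your output; `same` and the sample pairs are
hypothetical:

```python
import math


def same(old, new) -> bool:
    """Compare values directly, with no lossy serialization step in between."""
    if isinstance(old, float) and isinstance(new, float):
        # NaN != NaN under ==, so it needs an explicit case.
        return old == new or (math.isnan(old) and math.isnan(new))
    if isinstance(old, str) and isinstance(new, str):
        # Assumption: line endings and trailing whitespace carry no meaning.
        return ([line.rstrip() for line in old.splitlines()]
                == [line.rstrip() for line in new.splitlines()])
    if isinstance(old, list) and isinstance(new, list):
        return len(old) == len(new) and all(map(same, old, new))
    return old == new


nan, inf = math.nan, math.inf
MUST_MATCH = [(nan, nan), ("ok\r\n", "ok\n"), ([1.0, -inf], [1.0, -inf])]
MUST_DIFFER = [(nan, None), (nan, -inf), ("a b", "ab")]

print(all(same(a, b) for a, b in MUST_MATCH))   # True
print(any(same(a, b) for a, b in MUST_DIFFER))  # False
```

The second list matters as much as the first: a serializer that maps both
`NaN` and `-Infinity` to `null` can also hide a real divergence.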

## If you're redesigning

Three things change and one thing breaks:

- The rulebook becomes a **design document** (what the new architecture is),
  not a lookup table (how each construct translates).
- The **bakeoff is invalid** — a diff between rule-following and native
  translations measures your redesign, not your rules. Substitute: adversarial
  review of the design doc itself, plus disposable full runs — run the whole
  migration cheaply, review what came out, fix the rules, throw the run away.
- The unit of work is a module or subsystem, not a file.
- Behavior matching still works unchanged — it never sees your internals.

## When you don't need this kit

JavaScript→TypeScript is the most common migration by volume, and you mostly
don't need any of this: TypeScript is a superset, adoption can be incremental,
file by file, with no parallel codebase. Use this kit when the move is total —
when every file must cross and the old language ends up deleted.

## What's in the box

```
prompts/         eight paste-ready prompts (00-feasibility, 00b-judge-setup → 06-post-parity)
templates/       RULEBOOK.md, inventory.tsv, settings.json (+ why each rule exists)
scripts/         dependency mappers (Python, JS/TS, C headers) + queue runner + manifest builder + build daemon
fixtures/        test trees + expected outputs for every script
skill/           a Claude Code skill that walks the six steps
examples/        a complete example run — filled-in rulebook, inventory, diff report, parity scripts
CLAUDE.md        the operating manual Claude Code reads when opened here
RUN-NOTES.md     receipts from this kit's own test runs
```

## A note on cost and rate limits

A production-scale port can consume billions of input tokens inside two weeks.
The process works at any rate limit; the calendar doesn't. At standard API
limits, expect the same steps to take more wall-clock time. Budget with a
visible multiplication: units of work × per-unit estimate, never a vibes
number. And weigh the figure against what the spend buys: most of the
multiplier is the review topology, and in testing that's where the catches came
from (see `RUN-NOTES.md`).
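
A sketch of that multiplication for Step 3's per-unit pipeline (implementer,
two reviewers, fixer). Every number here is a made-up placeholder, not a
measurement or a published limit; substitute your own estimates:

```python
# All figures below are hypothetical placeholders.
UNITS = 1_500
TOKENS_PER_UNIT = {
    "implementer": 120_000,
    "reviewer_1": 80_000,
    "reviewer_2": 80_000,
    "fixer": 60_000,
}
TOKENS_PER_MINUTE = 500_000  # assumed rate limit

per_unit = sum(TOKENS_PER_UNIT.values())
total = UNITS * per_unit
# Lower bound: assumes the rate limit is saturated the whole time.
min_hours = total / TOKENS_PER_MINUTE / 60

print(f"{UNITS:,} x {per_unit:,} = {total:,}")  # 1,500 x 340,000 = 510,000,000
print(f"at least {min_hours:.1f} hours")        # at least 17.0 hours
```

Changing the rate limit moves only the hours; the token total stays put.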

## Contributing

This is reference code published as a blog companion and is not accepting
contributions. You're welcome to fork it and adapt the dependency mappers for
your ecosystem.

## License

Apache-2.0 — see [LICENSE](LICENSE).